# Knowledge Work Plugins

> [!IMPORTANT]
> **This repository only hosts Anthropic's own plugins.** `.claude-plugin/marketplace.json` is not the list of all Claude plugins. Find plugins at [claude.ai/plugins](https://claude.ai/plugins) and submit yours at [claude.ai/directory/manage](https://claude.ai/directory/manage). Pull requests here are not actively maintained.

Plugins that turn Claude into a specialist for your role, team, and company. Built for [Claude Cowork](https://claude.com/product/cowork) and also compatible with [Claude Code](https://claude.com/product/claude-code).

## Why Plugins

In Cowork, you set the goal and Claude delivers finished, professional work. Plugins let you go further: tell Claude how you like work done, which tools and data to pull from, how to handle critical workflows, and which slash commands to expose, so your team gets better and more consistent outcomes.

Each plugin bundles the skills, connectors, slash commands, and sub-agents for a specific job function. Out of the box, a plugin gives Claude a strong starting point for helping anyone in that role. The real power comes when you customize it with your company's tools, terminology, and processes, so Claude works as if it were built for your team.

## Plugin Marketplace

We're open-sourcing 11 plugins built on and inspired by our own work:

| Plugin | How it helps | Connectors |
|--------|-------------|------------|
| **[productivity](./productivity)** | Manage tasks, calendars, daily workflows, and personal context so you spend less time repeating yourself. | Slack, Notion, Asana, Linear, Jira, Monday, ClickUp, Microsoft 365 |
| **[sales](./sales)** | Research prospects, prep for calls, review your pipeline, draft outreach, and build competitive battlecards. | Slack, HubSpot, Close, Clay, ZoomInfo, Notion, Jira, Fireflies, Microsoft 365 |
| **[customer-support](./customer-support)** | Triage tickets, draft responses, package escalations, research customer context, and turn resolved issues into knowledge base articles. | Slack, Intercom, HubSpot, Guru, Jira, Notion, Microsoft 365 |
| **[product-management](./product-management)** | Write specs, plan roadmaps, synthesize user research, keep stakeholders updated, and track the competitive landscape. | Slack, Linear, Asana, Monday, ClickUp, Jira, Notion, Figma, Amplitude, Pendo, Intercom, Fireflies |
| **[marketing](./marketing)** | Draft content, plan campaigns, enforce brand voice, brief on competitors, and report on performance across channels. | Slack, Canva, Figma, HubSpot, Amplitude, Notion, Ahrefs, SimilarWeb, Klaviyo |
| **[legal](./legal)** | Review contracts, triage NDAs, navigate compliance, assess risk, prep for meetings, and draft templated responses. | Slack, Box, Egnyte, Jira, Microsoft 365 |
| **[finance](./finance)** | Prep journal entries, reconcile accounts, generate financial statements, analyze variances, manage close, and support audits. | Snowflake, Databricks, BigQuery, Slack, Microsoft 365 |
| **[data](./data)** | Query, visualize, and interpret datasets — write SQL, run statistical analysis, build dashboards, and validate your work before sharing. | Snowflake, Databricks, BigQuery, Definite, Hex, Amplitude, Jira |
| **[enterprise-search](./enterprise-search)** | Find anything across email, chat, docs, and wikis — one query across all your company's tools. | Slack, Notion, Guru, Jira, Asana, Microsoft 365 |
| **[bio-research](./bio-research)** | Connect to preclinical research tools and databases (literature search, genomics analysis, target prioritization) to accelerate early-stage life sciences R&D. | PubMed, BioRender, bioRxiv, ClinicalTrials.gov, ChEMBL, Synapse, Wiley, Owkin, Open Targets, Benchling |
| **[cowork-plugin-management](./cowork-plugin-management)** | Create new plugins or customize existing ones for your organization's specific tools and workflows. | None |

Install these directly from Cowork, browse the full collection here on GitHub, or build your own.

## Getting Started

### Cowork

Install plugins from [claude.com/plugins](https://claude.com/plugins/).

### Claude Code

```bash
# Add the marketplace first
claude plugin marketplace add anthropics/knowledge-work-plugins

# Then install a specific plugin
claude plugin install sales@knowledge-work-plugins
```

Once installed, plugins activate automatically. Skills apply when they are relevant to the task, and slash commands become available in your session (e.g., `/sales:call-prep`, `/data:write-query`).
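
If you want several plugins at once, the same two commands can be wrapped in a loop. This is a minimal sketch: the plugin selection is only an example, and the `run` helper and `DRY_RUN` variable are hypothetical conveniences, not part of the `claude` CLI.

```bash
set -eu

MARKETPLACE="knowledge-work-plugins"
PLUGINS="sales data finance"   # Assumption: example selection, pick your own
DRY_RUN="${DRY_RUN:-1}"        # Hypothetical switch: 1 prints commands, 0 runs them

# Hypothetical helper: print the command in dry-run mode, otherwise execute it
run() {
  if [ "$DRY_RUN" = "1" ]; then
    echo "$*"
  else
    "$@"
  fi
}

# Add the marketplace once, then install each plugin as <plugin>@<marketplace>
run claude plugin marketplace add "anthropics/${MARKETPLACE}"
for plugin in $PLUGINS; do
  run claude plugin install "${plugin}@${MARKETPLACE}"
done
```

Run the script as-is to review the commands, then rerun it with `DRY_RUN=0` to install.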

## How Plugins Work

Every plugin follows the same basic structure:

```
plugin-name/
├── .claude-plugin/plugin.json   # Manifest
├── .mcp.json                    # Tool connections
├── commands/                    # Slash commands you invoke explicitly
└── skills/                      # Domain knowledge Claude draws on automatically
```

- **Skills** encode the domain expertise, best practices, and step-by-step workflows Claude needs to help you. Claude draws on them automatically when relevant.
- **Commands** are explicit actions you trigger (e.g., `/finance:reconciliation`, `/product-management:write-spec`).
- **Connectors** use [MCP servers](https://modelcontextprotocol.io/) to wire Claude to the external tools your role depends on: CRMs, project trackers, data warehouses, design tools, and more.
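
Command names follow a `/<plugin>:<command>` pattern, so you can get a rough inventory from the files on disk. This sketch assumes that each `commands/<name>.md` file maps to one command and that the directory name matches the plugin name; `list_commands` and the demo directory are hypothetical.

```bash
set -eu

# Hypothetical helper: print one /<plugin>:<command> line per command file.
# Assumption: the directory name is the plugin name and the file name is the command name.
list_commands() {
  plugin_dir="${1%/}"
  plugin="$(basename "$plugin_dir")"
  for file in "$plugin_dir"/commands/*.md; do
    [ -e "$file" ] || continue   # Skip the literal glob when no files match
    echo "/${plugin}:$(basename "$file" .md)"
  done
}

# Hypothetical stand-in directory so the example runs without a clone of this repo
demo="$(mktemp -d)/finance"
mkdir -p "$demo/commands"
touch "$demo/commands/reconciliation.md"

list_commands "$demo"   # prints /finance:reconciliation
```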

Every component is a plain Markdown or JSON file, with no code, infrastructure, or build steps.
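
Because everything is a file, a skeleton plugin can be scaffolded with a few shell commands. In this minimal sketch, the `recruiting` plugin, its command, and its skill are hypothetical. The manifest fields, the `mcpServers` key, the front matter, and the `skills/<name>/SKILL.md` layout are assumptions, so compare them with an existing plugin in this repository before relying on them.

```bash
set -eu

# Hypothetical plugin, created in a temporary directory
plugin="$(mktemp -d)/recruiting"
mkdir -p "$plugin/.claude-plugin" "$plugin/commands" "$plugin/skills/interview-rubric"

# Manifest (assumption: these fields are sufficient for a minimal plugin)
cat > "$plugin/.claude-plugin/plugin.json" <<'EOF'
{
  "name": "recruiting",
  "version": "0.1.0",
  "description": "Draft job posts and structure interview feedback."
}
EOF

# Tool connections (assumption: top-level mcpServers key), empty for now
cat > "$plugin/.mcp.json" <<'EOF'
{
  "mcpServers": {}
}
EOF

# A command the user invokes explicitly (assumption: front matter format)
cat > "$plugin/commands/write-job-post.md" <<'EOF'
---
description: Draft a job post from a short role summary
---
Ask for the role, level, and team, then draft a job post.
EOF

# A skill Claude draws on automatically (assumption: SKILL.md layout)
cat > "$plugin/skills/interview-rubric/SKILL.md" <<'EOF'
---
name: interview-rubric
description: Use when writing or reviewing interview feedback
---
Tie each rating to a specific observation from the interview.
EOF

# Show the files that were created
(cd "$plugin" && find . -type f | sort)
```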

## Making Them Yours

These plugins are generic starting points. They become much more useful when you customize them for how your company actually works:

- **Swap connectors** — Edit `.mcp.json` to point at your specific tool stack.
- **Add company context** — Drop your terminology, org structure, and processes into skill files so Claude understands your world.
- **Adjust workflows** — Modify skill instructions to match how your team actually does things, not how a textbook says to.
- **Build new plugins** — Use the `cowork-plugin-management` plugin or follow the structure above to create plugins for roles and workflows we haven't covered yet.
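
Swapping a connector and adding company context are both ordinary file edits. A minimal sketch, assuming a remote MCP server entry with `type` and `url` fields and using the `skills/<name>/SKILL.md` layout; `account-research` is a skill in the sales plugin, while the `crm` server, the `example.com` URLs, and the glossary entries are hypothetical.

```bash
set -eu

# Hypothetical stand-in for a local copy of a plugin
plugin="$(mktemp -d)/sales"
skill="$plugin/skills/account-research/SKILL.md"
mkdir -p "$(dirname "$skill")"
echo "# Account research" > "$skill"

# Assumption: shape of a remote MCP server entry; the URL is a placeholder
cat > "$plugin/.mcp.json" <<'EOF'
{
  "mcpServers": {
    "crm": { "type": "http", "url": "https://old-crm.example.com/mcp" }
  }
}
EOF

# Swap connectors: rewrite the host into a new file, then replace the original
sed 's|old-crm\.example\.com|new-crm.example.com|' "$plugin/.mcp.json" > "$plugin/.mcp.json.new"
mv "$plugin/.mcp.json.new" "$plugin/.mcp.json"

# Add company context: append a hypothetical glossary to the skill file
cat >> "$skill" <<'EOF'

## Company terminology
- "Design partner": an early customer who gives regular product feedback.
- "QBR": quarterly business review, owned by the account executive.
EOF
```

Appending context keeps the original skill instructions intact, which makes your changes easier to review in version control.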

As your team builds and shares plugins, Claude becomes a cross-functional expert. The context you define gets baked into every relevant interaction, so leaders and admins can spend less time enforcing processes and more time improving them.

## Contributing

Pull requests to this repository are not actively maintained. To publish your own plugin, submit it at [claude.ai/directory/manage](https://claude.ai/directory/manage).
